# Knowledge Graph Construction with Claude

Learn how to use Claude to build knowledge graphs from unstructured text. The guide covers four classical construction tasks: named entity recognition, relation extraction, entity resolution, and entity summarization.
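
As a rough illustration of how these tasks can fit together, here is a minimal sketch that assembles a graph from their outputs. It assumes relation extraction yields `(subject, relation, object)` triples and entity resolution yields an alias-to-canonical-name map. The sample data, `build_graph`, and both formats are hypothetical, and hand-written values stand in for the calls to Claude.

```python
from collections import defaultdict

# Assumption: hypothetical output of entity recognition + relation extraction.
raw_triples = [
    ("Ada Lovelace", "collaborated_with", "Charles Babbage"),
    ("Lovelace", "wrote_notes_on", "Analytical Engine"),
    ("Babbage", "designed", "Analytical Engine"),
]

# Assumption: hypothetical output of entity resolution (alias -> canonical name).
aliases = {"Lovelace": "Ada Lovelace", "Babbage": "Charles Babbage"}


def build_graph(triples, alias_map):
    """Hypothetical helper: map each subject to its set of (relation, object) edges."""
    graph = defaultdict(set)
    for subj, rel, obj in triples:
        # Rewrite both endpoints to canonical names; names without an alias pass through.
        graph[alias_map.get(subj, subj)].add((rel, alias_map.get(obj, obj)))
    return dict(graph)


graph = build_graph(raw_triples, aliases)
print(sorted(graph))  # ['Ada Lovelace', 'Charles Babbage']
```

Without the alias map, "Lovelace" and "Ada Lovelace" would become separate nodes. Once they are merged, the edges collected for one entity (for example, `graph["Ada Lovelace"]`) are one plausible input to entity summarization.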

## Contents

- `guide.ipynb`: Main tutorial notebook
- `data/`: Gold-standard triples for evaluation
- `evaluation/`: Precision/recall scoring scripts

For evaluation instructions, see `evaluation/README.md`.
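
To give a feel for what precision and recall mean for triples, here is a minimal sketch, using the matching rule from `evaluation/README.md`: a relation counts as a hit if its source and target, after lowercasing and alias mapping, match a gold (source, target) pair. The helper names, sample triples, and sample alias map are hypothetical.

```python
ALIASES = {"babbage": "charles babbage"}  # sample stand-in for data/alias_map.json


def normalize(triple):
    """Hypothetical helper: lowercase source and target, map known aliases, ignore the predicate."""
    source, _, target = triple
    return tuple(ALIASES.get(name.lower(), name.lower()) for name in (source, target))


def precision_recall(predicted, gold):
    """Hypothetical scorer. Triples match if their normalized (source, target) pairs are equal."""
    pred_set = {normalize(t) for t in predicted}
    gold_set = {normalize(t) for t in gold}
    hits = len(pred_set & gold_set)
    # Precision: share of predicted triples found in gold.
    precision = hits / len(pred_set) if pred_set else 0.0
    # Recall: share of gold triples that were predicted.
    recall = hits / len(gold_set) if gold_set else 0.0
    return precision, recall


# Illustrative triples, not taken from data/.
gold = [
    ("Charles Babbage", "designed", "Analytical Engine"),
    ("Ada Lovelace", "wrote_notes_on", "Analytical Engine"),
    ("Ada Lovelace", "born_in", "London"),
]
predicted = [
    ("babbage", "designed", "analytical engine"),  # matches after normalizing
    ("Ada Lovelace", "annotated", "Analytical Engine"),  # different relation label: still a hit
]

p, r = precision_recall(predicted, gold)
print(f"precision={p:.2f} recall={r:.2f}")  # precision=1.00 recall=0.67
```

Predicate wording is ignored: a synonymous relation label still counts, but so would a semantically wrong one, which makes relation recall an upper bound. An unresolved alias lowers both precision and recall.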
