# Knowledge Graph Extraction Evaluation

Scores entity and relation extraction against the hand-labeled gold set in `../data/sample_triples.json`.

## Running

From the repository root, install dependencies and set your API key:

```bash
uv sync --all-extras
cp .env.example .env  # then edit .env to add ANTHROPIC_API_KEY
```

Then run the evaluation script:

```bash
uv run python capabilities/knowledge_graph/evaluation/eval_extraction.py
```

## Metrics

**Entity P/R/F1** (precision, recall, F1): an extracted entity counts as a true positive if its canonicalized name matches the canonicalized name of a gold entity in the same document. Canonicalization lowercases the name and maps known surface-form variants to a single form ("National Aeronautics and Space Administration" → "nasa") via `data/alias_map.json`.
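
A minimal sketch of this entity scoring, not the code in `eval_extraction.py`. It assumes the alias map is a flat lookup from lowercase variant to canonical name, that duplicate mentions within a document count once, and that counts are pooled across documents (micro-averaging). The function names, document IDs, and sample entities are hypothetical.

```python
# Hypothetical stand-in for alias_map.json.
# Assumed format: lowercase variant -> canonical name.
ALIAS_MAP = {"national aeronautics and space administration": "nasa"}


def canonicalize(name: str) -> str:
    """Lowercase the name, then resolve it through the alias map if listed."""
    key = name.strip().lower()
    return ALIAS_MAP.get(key, key)


def score_entities(
    predicted: dict[str, list[str]], gold: dict[str, list[str]]
) -> tuple[float, float, float]:
    """Return micro-averaged (precision, recall, F1) over all documents."""

    def keyed(docs: dict[str, list[str]]) -> set[tuple[str, str]]:
        # Pairing each name with its document ID restricts matches to the same
        # document; the set collapses duplicate mentions (an assumption).
        return {(doc, canonicalize(n)) for doc, names in docs.items() for n in names}

    pred_set, gold_set = keyed(predicted), keyed(gold)
    tp = len(pred_set & gold_set)
    precision = tp / len(pred_set) if pred_set else 0.0
    recall = tp / len(gold_set) if gold_set else 0.0
    total = precision + recall
    f1 = 2 * precision * recall / total if total else 0.0
    return precision, recall, f1


# Hypothetical sample data, not taken from the gold set.
gold = {"doc1": ["NASA", "Apollo 11"], "doc2": ["Neil Armstrong", "Buzz Aldrin"]}
predicted = {
    "doc1": ["National Aeronautics and Space Administration", "Neil Armstrong"],
    "doc2": ["Neil Armstrong"],
}
p, r, f1 = score_entities(predicted, gold)
print(f"P={p:.2f} R={r:.2f} F1={f1:.2f}")  # P=0.67 R=0.50 F1=0.57
```

In this sample, "Neil Armstrong" is a true positive in `doc2` but a false positive in `doc1`, because the gold list for `doc1` does not include him.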

**Relation P/R/F1** — a relation counts as a true positive if both canonicalized endpoints match a gold (source, target) pair. **Predicate wording is ignored**: "commanded" and "was commander of" both count, but so would a semantically wrong predicate like "destroyed" between the same two entities. This makes the reported relation recall an upper bound — it measures whether the extractor found the right *connections*, not whether it labeled them correctly. For stricter scoring you would add a predicate-similarity check (e.g. a Claude judge call per candidate pair).
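
The gap between endpoint-only and predicate-aware scoring can be sketched as follows. This assumes already-canonicalized `(source, predicate, target)` triples from a single document and treats direction as significant. The `same_predicate` hook is hypothetical, and a small synonym table is swapped in where a judge call would go, so the example runs offline.

```python
from typing import Callable, Optional

# Assumed shape: (source, predicate, target) with canonicalized endpoints.
Triple = tuple[str, str, str]


def score_relations(
    predicted: list[Triple],
    gold: list[Triple],
    same_predicate: Optional[Callable[[str, str], bool]] = None,
) -> tuple[float, float]:
    """Return (precision, recall); predicates are ignored unless a check is given."""

    def matches(pred: Triple, ref: Triple) -> bool:
        if (pred[0], pred[2]) != (ref[0], ref[2]):
            return False  # endpoints must agree, in order
        return same_predicate is None or same_predicate(pred[1], ref[1])

    # Precision counts predictions with a gold match; recall counts gold triples found.
    correct = sum(any(matches(p, g) for g in gold) for p in predicted)
    found = sum(any(matches(p, g) for p in predicted) for g in gold)
    precision = correct / len(predicted) if predicted else 0.0
    recall = found / len(gold) if gold else 0.0
    return precision, recall


# Hypothetical synonym table standing in for a judge call.
SYNONYMS = {"was commander of": "commanded"}


def synonym_check(a: str, b: str) -> bool:
    return SYNONYMS.get(a, a) == SYNONYMS.get(b, b)


# Hypothetical sample data, not taken from the gold set.
gold = [("neil armstrong", "commanded", "apollo 11"), ("nasa", "launched", "apollo 11")]
predicted = [
    ("neil armstrong", "was commander of", "apollo 11"),
    ("nasa", "destroyed", "apollo 11"),  # right endpoints, wrong predicate
]
lenient = score_relations(predicted, gold)
strict = score_relations(predicted, gold, synonym_check)
print(lenient)  # (1.0, 1.0)
print(strict)  # (0.5, 0.5)
```

The predicate check can only remove matches, so under this counting the strict precision and recall never exceed the endpoint-only values.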

## Expected baseline

The ranges below were recorded with `claude-haiku-4-5` and the extraction prompt from the guide; the script now defaults to `claude-haiku-5-5`, so re-run it to refresh them:

| Metric | P | R | F1 |
|---|---|---|---|
| Entities | 0.80–0.90 | 0.70–0.85 | 0.75–0.85 |
| Relations | 0.70–0.85 | 0.55–0.70 | 0.60–0.75 |

These ranges are indicative; actual scores vary run-to-run due to model non-determinism.
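
As a rough consistency check on the table, assuming the standard definition of F1 as the harmonic mean of precision $P$ and recall $R$, the endpoints of the relation ranges give:

$$
F_1 = \frac{2PR}{P + R}, \qquad
\frac{2(0.70)(0.55)}{0.70 + 0.55} \approx 0.62, \qquad
\frac{2(0.85)(0.70)}{0.85 + 0.70} \approx 0.77
$$

The same calculation for entities gives about 0.75 and 0.87. The high endpoints land slightly above the listed F1 ranges, which is plausible if the best precision and the best recall do not occur in the same run.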

Relation recall is the lowest score in the table and the hardest to raise: the extractor tends to be conservative, preferring fewer high-confidence edges over exhaustive coverage. Tuning the extraction prompt for coverage (e.g. "extract every stated relationship, even minor ones") typically raises recall at the cost of precision.
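
Whether that trade improves F1 depends on how many of the extra edges are correct. A small sketch with hypothetical counts (not measured results), assuming each predicted edge matches at most one gold edge and vice versa:

```python
def prf_from_counts(tp: int, n_pred: int, n_gold: int) -> tuple[float, float, float]:
    """Return (precision, recall, F1), assuming one-to-one matching and nonzero totals."""
    # With one-to-one matching, F1 simplifies to 2 * tp / (n_pred + n_gold).
    return tp / n_pred, tp / n_gold, 2 * tp / (n_pred + n_gold)


# Hypothetical counts: a conservative run, then 40 extra edges at two hit rates.
runs = {
    "baseline": prf_from_counts(tp=60, n_pred=75, n_gold=100),
    "+40 edges, 20 correct": prf_from_counts(tp=80, n_pred=115, n_gold=100),
    "+40 edges, 10 correct": prf_from_counts(tp=70, n_pred=115, n_gold=100),
}
for name, (p, r, f1) in runs.items():
    print(f"{name}: P={p:.2f} R={r:.2f} F1={f1:.2f}")
# baseline: P=0.80 R=0.60 F1=0.69
# +40 edges, 20 correct: P=0.70 R=0.80 F1=0.74
# +40 edges, 10 correct: P=0.61 R=0.70 F1=0.65
```

Under this assumption, the extra edges raise F1 exactly when the fraction of them that is correct exceeds half the current F1 (about 0.34 for this baseline).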
